# Deepgram <> Claude Cookbooks

[Deepgram](https://deepgram.com/) is a foundational AI company providing the speech-to-text, text-to-speech, text-to-text, and language intelligence capabilities you need to make your data readable and actionable by humans or machines.

* The [Pre-Recorded Audio Notebook](./prerecorded_audio.ipynb) shows you how to transcribe pre-recorded audio using Deepgram.

# More about Deepgram

Here are some of our favorite resources for getting started:
- [API Playground](https://playground.deepgram.com/)
- [Starter Apps](https://github.com/deepgram-starters)
- [Python SDK](https://github.com/deepgram/deepgram-python-sdk)
- [Node SDK](https://github.com/deepgram/deepgram-node-sdk)
- [.NET SDK](https://github.com/deepgram/deepgram-dotnet-sdk)
- [Go SDK](https://github.com/deepgram/deepgram-go-sdk)
- [Documentation](https://developers.deepgram.com/documentation/)
- [Blog posts](https://deepgram.com/learn)

# Our Community

Do you have a question or comment, or do you want to connect? Head over to our [GitHub Discussions](https://github.com/orgs/deepgram/discussions) or join us on [Discord](https://discord.com/invite/xWRaCDBtW4).


# Get Started

If you're ready to start using Deepgram, head over to the [Deepgram Console](https://console.deepgram.com/signup) to get your free API key and credits, then start building with our powerful speech, text, and intelligence [APIs](https://developers.deepgram.com/reference/).
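
Once you have a key, a first speech-to-text call might look like the minimal sketch below, which sends a hosted audio URL over plain HTTP using only the Python standard library. The `/v1/listen` endpoint, the `Token` authorization scheme, and the response shape are assumptions to check against the API reference. The helper functions and the `DEEPGRAM_API_KEY` and `AUDIO_URL` environment variables are hypothetical names chosen for illustration.

```python
import json
import os
import urllib.request

# Assumption: endpoint for pre-recorded audio; confirm in the API reference.
LISTEN_URL = "https://api.deepgram.com/v1/listen"


def build_request(audio_url, api_key):
    """Hypothetical helper: build (but do not send) a transcription request."""
    return urllib.request.Request(
        LISTEN_URL,
        data=json.dumps({"url": audio_url}).encode("utf-8"),
        headers={
            # Assumption: the key is sent using the "Token" scheme.
            "Authorization": f"Token {api_key}",
            "Content-Type": "application/json",
        },
        method="POST",
    )


def extract_transcript(payload):
    """Hypothetical helper: return the first alternative of the first channel."""
    # Assumption: results -> channels -> alternatives -> transcript.
    return payload["results"]["channels"][0]["alternatives"][0]["transcript"]


def transcribe(audio_url, api_key):
    """Hypothetical helper: send the request and return the transcript text."""
    with urllib.request.urlopen(build_request(audio_url, api_key)) as response:
        return extract_transcript(json.load(response))


# Hypothetical environment variable names; no request is sent unless both are set.
api_key = os.environ.get("DEEPGRAM_API_KEY")
audio_url = os.environ.get("AUDIO_URL")
if api_key and audio_url:
    print(transcribe(audio_url, api_key))
```

Reading the key from the environment keeps it out of your source code. For anything beyond a quick test, one of the SDKs is likely a better fit than hand-built requests.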

